# Demos

Art-of-the-possible demos: each one pairs a result with the story of how it was made. These are not starter templates to fork (see [anthropics/claude-quickstarts](https://github.com/anthropics/claude-quickstarts) for those); the point is to show what Claude did and how we prompted it.

One folder per demo. Each follows [`_template/README.md`](../_template/README.md) and documents the model used (publicly available models only), the prompts, and what did not work.
